# Building Effective Agents Cookbook

Reference implementation for [Building Effective Agents](https://anthropic.com/research/building-effective-agents) by Erik Schluntz and Barry Zhang.

This repository contains minimal example implementations of common agent workflows discussed in the blog post:

- Basic Building Blocks
  - Prompt Chaining
  - Routing
  - Multi-LLM Parallelization
- Advanced Workflows
  - Orchestrator-Subagents
  - Evaluator-Optimizer
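
The workflows listed above differ mainly in control flow, which the minimal sketch here tries to make visible side by side. It is an illustration under stated assumptions, not the code in the notebooks: it assumes an LLM call is any function from a prompt string to a reply string, and every name (`LLM`, `chain`, `route`, `parallel`, `orchestrate`, `evaluate_optimize`), prompt, and convention (such as the `PASS` reply) is hypothetical.

```python
from concurrent.futures import ThreadPoolExecutor
from typing import Callable, Dict, List

# Assumption: an LLM call is any function mapping a prompt to a reply.
# All function names and prompt strings in this sketch are hypothetical.
LLM = Callable[[str], str]


def chain(llm: LLM, steps: List[str], text: str) -> str:
    """Prompt chaining: each step's output becomes the next step's input."""
    for step in steps:
        text = llm(f"{step}\n{text}")
    return text


def route(llm: LLM, routes: Dict[str, str], text: str) -> str:
    """Routing: classify the input, then run the prompt for that category."""
    label = llm(f"Classify as one of: {', '.join(routes)}.\n{text}").strip()
    if label not in routes:
        raise ValueError(f"unknown route: {label!r}")
    return llm(f"{routes[label]}\n{text}")


def parallel(llm: LLM, prompt: str, inputs: List[str]) -> List[str]:
    """Parallelization: run independent calls concurrently, keeping input order."""
    with ThreadPoolExecutor() as pool:
        return list(pool.map(lambda item: llm(f"{prompt}\n{item}"), inputs))


def orchestrate(llm: LLM, task: str) -> str:
    """Orchestration: plan subtasks at runtime, delegate them, merge the results."""
    plan = llm(f"List subtasks, one per line.\n{task}")
    subtasks = [line.strip() for line in plan.splitlines() if line.strip()]
    results = parallel(llm, "Complete this subtask.", subtasks)
    return llm("Combine these results.\n" + "\n".join(results))


def evaluate_optimize(llm: LLM, task: str, max_rounds: int = 3) -> str:
    """Evaluator-optimizer: revise a draft until it passes or rounds run out."""
    draft = llm(f"Solve this task.\n{task}")
    for _ in range(max_rounds):
        feedback = llm(f"Reply PASS or give feedback.\nTask: {task}\nDraft: {draft}")
        if feedback.strip() == "PASS":  # assumed acceptance convention
            break
        draft = llm(f"Revise.\nTask: {task}\nDraft: {draft}\nFeedback: {feedback}")
    return draft


def stub_llm(prompt: str) -> str:
    """Offline stand-in for a model: drops the first line and appends '!'."""
    return prompt.split("\n", 1)[1] + "!"


if __name__ == "__main__":
    print(chain(stub_llm, ["Step one.", "Step two."], "hi"))  # hi!!
    print(parallel(stub_llm, "Process.", ["a", "b"]))  # ['a!', 'b!']
```

Passing the model call in as an argument lets the control flow run offline against a stub. In this sketch, `parallel` receives its inputs from the caller, while `orchestrate` asks the model to choose the subtasks.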

## Getting Started

See the Jupyter notebooks for detailed examples:

- [Basic Workflows](basic_workflows.ipynb)
- [Evaluator-Optimizer Workflow](evaluator_optimizer.ipynb)
- [Orchestrator-Workers Workflow](orchestrator_workers.ipynb)
- [Async Multi-Agent Orchestration](async_multi_agent_orchestration.ipynb)
- [Multi-Agent Teams Under Latency Pressure and Budgets](latency_multi_agent.ipynb)
- [Build a Self-Improving Harness from Human Feedback](self_improving_harness/self_improving_harness.ipynb)
